Anthropic EU General-Purpose AI Code of Practice Form