Claude Tag is coming to Microsoft Teams

Claude Tag launched in Slack and is now coming to Microsoft Teams.