Critical Infrastructure Defense Program Interest Form
If you’re a critical infrastructure defender who would like to get involved as we expand the program, please fill out the interest form.