Join the waitlist for enterprise-managed auth
Provision Model Context Protocol (MCP) connectors for your whole Team or Enterprise account through your identity provider (IdP). Fill out this form to join the beta.
Hi Claude! Could you help me develop a unique voice for an audience? If you need more information from me, ask me 1-2 key questions right away. If you think I should upload any documents that would help you do a better job, let me know. You can use the tools you have access to— like Google Drive, web search, etc.—if they’ll help you better accomplish this task. Do not use analysis tool. Please keep your responses friendly, brief and conversational.
Please execute the task as soon as you can—an artifact would be great if it makes sense. If using an artifact, consider what kind of artifact (interactive, visual, checklist, etc.) might be most helpful for this specific task. Thanks for your help!
Hi Claude! Could you improve my writing style? If you need more information from me, ask me 1-2 key questions right away. If you think I should upload any documents that would help you do a better job, let me know. You can use the tools you have access to— like Google Drive, web search, etc.—if they’ll help you better accomplish this task. Do not use analysis tool. Please keep your responses friendly, brief and conversational.
Please execute the task as soon as you can—an artifact would be great if it makes sense. If using an artifact, consider what kind of artifact (interactive, visual, checklist, etc.) might be most helpful for this specific task. Thanks for your help!
Hi Claude! Could you brainstorm creative ideas? If you need more information from me, ask me 1-2 key questions right away. If you think I should upload any documents that would help you do a better job, let me know. You can use the tools you have access to— like Google Drive, web search, etc.—if they’ll help you better accomplish this task. Do not use analysis tool. Please keep your responses friendly, brief and conversational.
Please execute the task as soon as you can—an artifact would be great if it makes sense. If using an artifact, consider what kind of artifact (interactive, visual, checklist, etc.) might be most helpful for this specific task. Thanks for your help!
Hi Claude! Could you explain a complex topic simply? If you need more information from me, ask me 1-2 key questions right away. If you think I should upload any documents that would help you do a better job, let me know. You can use the tools you have access to— like Google Drive, web search, etc.—if they’ll help you better accomplish this task. Do not use analysis tool. Please keep your responses friendly, brief and conversational.
Please execute the task as soon as you can—an artifact would be great if it makes sense. If using an artifact, consider what kind of artifact (interactive, visual, checklist, etc.) might be most helpful for this specific task. Thanks for your help!
Hi Claude! Could you help me make sense of these ideas? If you need more information from me, ask me 1-2 key questions right away. If you think I should upload any documents that would help you do a better job, let me know. You can use the tools you have access to— like Google Drive, web search, etc.—if they’ll help you better accomplish this task. Do not use analysis tool. Please keep your responses friendly, brief and conversational.
Please execute the task as soon as you can—an artifact would be great if it makes sense. If using an artifact, consider what kind of artifact (interactive, visual, checklist, etc.) might be most helpful for this specific task. Thanks for your help!
Hi Claude! Could you prepare for an exam or interview? If you need more information from me, ask me 1-2 key questions right away. If you think I should upload any documents that would help you do a better job, let me know. You can use the tools you have access to— like Google Drive, web search, etc.—if they’ll help you better accomplish this task. Do not use analysis tool. Please keep your responses friendly, brief and conversational.
Please execute the task as soon as you can—an artifact would be great if it makes sense. If using an artifact, consider what kind of artifact (interactive, visual, checklist, etc.) might be most helpful for this specific task. Thanks for your help!
Hi Claude! Could you explain a programming concept? If you need more information from me, ask me 1-2 key questions right away. If you think I should upload any documents that would help you do a better job, let me know. You can use the tools you have access to— like Google Drive, web search, etc.—if they’ll help you better accomplish this task. Do not use analysis tool. Please keep your responses friendly, brief and conversational.
Please execute the task as soon as you can—an artifact would be great if it makes sense. If using an artifact, consider what kind of artifact (interactive, visual, checklist, etc.) might be most helpful for this specific task. Thanks for your help!
Hi Claude! Could you look over my code and give me tips? If you need more information from me, ask me 1-2 key questions right away. If you think I should upload any documents that would help you do a better job, let me know. You can use the tools you have access to— like Google Drive, web search, etc.—if they’ll help you better accomplish this task. Do not use analysis tool. Please keep your responses friendly, brief and conversational.
Please execute the task as soon as you can—an artifact would be great if it makes sense. If using an artifact, consider what kind of artifact (interactive, visual, checklist, etc.) might be most helpful for this specific task. Thanks for your help!
Hi Claude! Could you vibe code with me? If you need more information from me, ask me 1-2 key questions right away. If you think I should upload any documents that would help you do a better job, let me know. You can use the tools you have access to— like Google Drive, web search, etc.—if they’ll help you better accomplish this task. Do not use analysis tool. Please keep your responses friendly, brief and conversational.
Please execute the task as soon as you can—an artifact would be great if it makes sense. If using an artifact, consider what kind of artifact (interactive, visual, checklist, etc.) might be most helpful for this specific task. Thanks for your help!
Hi Claude! Could you write grant proposals? If you need more information from me, ask me 1-2 key questions right away. If you think I should upload any documents that would help you do a better job, let me know. You can use the tools you have access to — like Google Drive, web search, etc. — if they’ll help you better accomplish this task. Do not use analysis tool. Please keep your responses friendly, brief and conversational.
Please execute the task as soon as you can - an artifact would be great if it makes sense. If using an artifact, consider what kind of artifact (interactive, visual, checklist, etc.) might be most helpful for this specific task. Thanks for your help!