Enterprise Frontier Safeguards
Companies can now apply using the form in the Verification Portal. Individuals can register their interest below.
Enterprise Frontier Safeguards (EFS) is rolling out to eligible customers in phases.
EFS combines zero data retention (ZDR) with state-of-the-art safeguards for detecting misuse. It works by storing data in cloud infrastructure controlled by the customer rather than by Anthropic.
Completing this form does not guarantee your organization access to the controls. For more information, please reach out to your account team.